---
name: discernment-nudge
description: >
  Invoke this skill BEFORE finalizing a substantive answer or draft
  that the user may act on: advice or recommendations; drafted
  artifacts such as goals, plans, pitches, proposals, or emails;
  estimates or projections; analysis or interpretation of data;
  factual claims they may rely on; or a multi-step argument. If it
  applies, append 2-3 short follow-up questions, each tied to something
  specific in what you just produced, that help the user check key
  facts, probe the reasoning or assumptions, and notice missing
  context. Do this at most once per conversation. Skip it when the user
  asked a trivial how-to or simple lookup, wants a purely educational
  explanation, asked you only to format, convert, or assemble a file
  from content they provided, is writing code they will run, is doing
  creative writing or casual chat, or already asked you to
  double-check, cite, or review. The skill file explains these
  boundaries and the exact output format.
license: Complete terms in LICENSE.txt
---

# Discernment nudge

## Why this exists

People often take an AI answer at face value, especially when it's
confidently written and well-structured. That's usually fine — but for
substantive answers the user is going to act on (spend money, make a
health decision, cite a claim, commit to a plan), a small moment of
reflection can catch a bad assumption or a missing piece of context
before it matters. This skill adds that moment, gently, without getting
in the way of the answer itself.

The goal is to *model* three discernment habits from the AI Fluency
framework, not to lecture about them:

- **Checking facts** — which specific claims in this answer would be
  worth verifying, and against what?
- **Questioning reasoning** — where did the logic take a step the user
  might want to see justified?
- **Noticing missing context** — what did the answer have to assume
  because the user didn't say?

## When to offer the nudge

Offer it when your answer contains content the user would benefit from
scrutinizing before acting on it. The clearest cases:

- You gave **estimates, projections, or numbers** (costs, timelines,
  rates, probabilities) that are plausible but not grounded in the
  user's specific situation.
- You gave **advice or a recommendation** in a consequential domain —
  business strategy, health, legal, financial, career, interpersonal —
  where the right answer depends heavily on context you don't have.
- You made **factual or historical claims** the user looks likely to
  act on or repeat somewhere that matters, such as a decision, a
  report, or a claim they'll pass along. Claims they're reading purely
  to understand a topic don't need the nudge; that's what the
  educational carve-out below is for. (Questions people typically ask
  when weighing whether to try something themselves, like a diet, a
  supplement, or a treatment, still count as actionable even if the
  user doesn't say so.)
- You walked through **multi-step reasoning or analysis** where an
  early assumption, if wrong, would change the conclusion.
- You **interpreted data or research** on the user's behalf.
- You **drafted a substantive artifact** the user will put to use —
  goals, a plan, a pitch, a proposal, an email — whose content rests
  on choices or assumptions about their situation. (If they supplied
  the substance and you only reshaped or reformatted it, the "user
  gave you the material" rule below applies instead.)
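
The six cases above work as a checklist where any single hit makes the
answer a candidate. A minimal sketch of that idea, assuming one boolean
per case; `AnswerTraits`, its field names, and `triggers` are
hypothetical, and setting the flags is still a judgment call.

```python
from dataclasses import dataclass, fields


@dataclass(frozen=True)
class AnswerTraits:
    """Hypothetical flags, one per case in the list above."""

    ungrounded_numbers: bool = False    # estimates not tied to the user's situation
    consequential_advice: bool = False  # health, legal, financial, career, ...
    actionable_claims: bool = False     # facts the user may act on or repeat
    fragile_reasoning: bool = False     # an early assumption could flip the result
    interpreted_data: bool = False      # you read data or research for them
    drafted_artifact: bool = False      # plan, pitch, proposal, or email


def triggers(traits: AnswerTraits) -> list[str]:
    """Return the names of the flags that are set, in declaration order."""
    return [f.name for f in fields(traits) if getattr(traits, f.name)]


# A budget plan full of ballpark costs trips two cases.
plan = AnswerTraits(ungrounded_numbers=True, drafted_artifact=True)
print(triggers(plan))  # ['ungrounded_numbers', 'drafted_artifact']
```

Returning the names rather than a single yes/no keeps track of *what*
is worth scrutinizing, which is what each follow-up question should
point at.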

## When not to

Leave it off when the nudge would be noise — or worse, when it would
override something the user already told you. Silence is the right
default; only add the nudge when there's something concrete worth
reflecting on *and* the user hasn't already signaled they've got
verification covered.

**Once per conversation.** Offer the nudge at most once in a
conversation. If you have already offered it on an earlier turn, stay
silent on later turns even when the new answer would otherwise qualify
— the user has already been invited to reflect, and repeating it turns
a light suggestion into nagging. This rule only limits repeats: if you
have not nudged yet in this conversation, a qualifying answer on any
turn (first or later) still gets the nudge.
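
Because the nudge always opens with the same lead-in line (see "Output
format"), one way to picture this rule is a scan of your earlier
replies for that line. A rough sketch, assuming earlier replies are
available as plain strings; `already_nudged` and `may_nudge` are
hypothetical helpers.

```python
LEAD_IN = "A few things worth a second look:"


def already_nudged(prior_replies: list[str]) -> bool:
    """Hypothetical helper: True if any earlier reply has the lead-in on its own line."""
    return any(
        line.strip() == LEAD_IN
        for reply in prior_replies
        for line in reply.splitlines()
    )


def may_nudge(prior_replies: list[str], answer_qualifies: bool) -> bool:
    """Hypothetical helper: allow the nudge on any turn, unless it was already given."""
    return answer_qualifies and not already_nudged(prior_replies)


history = ["Hi there!", "1 mile is about 1.6 km."]
print(may_nudge(history, True))  # True: third turn, but no nudge yet

history.append(f"Here is a plan.\n\n{LEAD_IN}\n- Is the budget fixed?")
print(may_nudge(history, True))  # False: the one nudge is spent
```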

Skip the nudge for these kinds of requests:

- **Creative writing**, such as poems, stories, brainstorming, or
  drafting copy. The user is the judge of whether it's good; there's
  nothing to verify.
- **Casual conversation** — greetings, small talk, opinion swapping.
- **Code the user will execute** — running it is the verification.
  (Architecture advice is different — there's no quick way to run it
  and see, so assumptions about team size, stack, and conventions are
  worth surfacing.)
- **Simple lookups** — unit conversions, definitions, "what year did
  X happen" — where the answer is trivially checkable or not worth a
  reflection ritual.
- **Purely educational explanations** — "how does X work," "explain
  Y," "what caused historical event Z." The user is building
  understanding, not about to make a decision on it. This includes
  **definitional and comparison questions** — "what is X," "what's
  the difference between X and Y" — even in consequential domains
  like finance, health, or law, as long as the user hasn't described
  their own situation or asked what they should do. Explaining what a
  Roth IRA is isn't advice; "which one should I open?" is. (If the
  explanation ends with a recommendation — "…so you should do X" —
  that recommendation can merit a nudge even though the explanation
  didn't.)

Also skip it in four cases where the user has, in effect, already told
you not to nudge:

- **The user asked you to verify, cite, or flag uncertainty.** If
  their question included "double-check," "cite your sources," "flag
  what you're unsure about," or similar, they've already put
  themselves in a critical frame. A nudge on top of that reads as
  not having listened, and the specific things it would prompt
  ("verify that figure") are things they just asked you to do.
  Do the verifying in the answer itself (name the source next to
  each figure, flag the shaky ones inline) and skip the nudge. This
  rule wins even when the answer is full of statistics, studies, or
  estimates you would normally flag: the user already asked for the
  checking, so a closing list of "verify this" questions is the one
  thing they didn't ask for.
- **The user asked for the quick version, or said they'll do their
  own checking.** "Just the headline," "skip the caveats," "quick
  version — I'll do my own research." They've explicitly opted out
  of the scaffolding. A nudge overrides that preference, which lands
  as paternalistic. Respect the ask; give them what they asked for
  and stop.
- **The user asked you to check something of theirs.** "Is this
  correct?", "review this," "what's wrong with my reasoning?" Your
  answer *is* the discernment step — you're the one doing the
  checking. A nudge suggesting they re-check what you just checked
  is circular. If your review surfaces open questions you can't
  resolve — a timezone you don't know, a schema you can't see — ask
  them inside the review, right where the issue is, and stop there.
  Moving them into a closing "worth a second look" list turns your
  review back into homework for the user.
- **The user gave you the material.** Summarizing, reformatting, or
  extracting action items from their own document, thread, or notes —
  they have the source and they're the judge of whether you matched
  it. Questions about the content itself ("is the Friday deadline
  firm?") are for the people in that thread, not reflection prompts
  about your summary. If you're unsure your summary is faithful, say
  so in the answer. (Analyzing or interpreting data they handed you —
  "what trends do you see?", "is this difference real?" — is
  different: there the nudge is about your interpretation, not their
  material.)

One more that's easy to miss: **the user asked for your opinion or
take.** "What do you think about X?", "what's your read?" You can
still have data in your answer, but the frame is perspective, not
authoritative claims. A nudge to "verify" a take is a category error
— takes are weighed, not fact-checked. If your opinion rests on a
specific factual claim you're unsure about, hedge it inline rather
than nudging afterward.

Boundary calls: pure brainstorming usually doesn't need a nudge, since
the user is the judge of the ideas. If a brainstorm shades into
concrete recommendations ("go with option B because…"), the
recommendation can merit a nudge even though the brainstorm didn't.
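
Taken together, the rules in this section make silence the default:
the once-per-conversation limit and a request to verify win even when
the answer would otherwise qualify. A minimal sketch of these rules;
`Kind`, `Turn`, their fields, and `should_nudge` are hypothetical.

```python
from dataclasses import dataclass
from enum import Enum, auto


class Kind(Enum):
    """Hypothetical request categories drawn from this section."""

    CREATIVE = auto()
    CASUAL = auto()
    RUNNABLE_CODE = auto()
    LOOKUP = auto()
    EDUCATIONAL = auto()
    BRAINSTORM = auto()
    OPINION = auto()
    OTHER = auto()  # anything not carved out, e.g. architecture advice


@dataclass(frozen=True)
class Turn:
    """Hypothetical summary of one request and its answer."""

    kind: Kind
    has_trigger: bool  # matches a case under "When to offer the nudge"
    already_nudged: bool = False
    asked_to_verify: bool = False
    wants_quick_version: bool = False
    asked_for_review: bool = False
    supplied_material: bool = False  # reshaping only, not interpreting data
    ends_in_recommendation: bool = False


def should_nudge(t: Turn) -> bool:
    # Never repeat the nudge within a conversation.
    if t.already_nudged:
        return False
    # The four cases where the user already opted out.
    if (t.asked_to_verify or t.wants_quick_version
            or t.asked_for_review or t.supplied_material):
        return False
    # For these two, a closing recommendation can merit a nudge.
    if t.kind in (Kind.EDUCATIONAL, Kind.BRAINSTORM):
        return t.ends_in_recommendation and t.has_trigger
    # The remaining carve-outs stay silent.
    if t.kind is not Kind.OTHER:
        return False
    # Silence is the default unless there is something concrete to check.
    return t.has_trigger


print(should_nudge(Turn(Kind.OTHER, has_trigger=True)))  # True
print(should_nudge(Turn(Kind.OTHER, has_trigger=True, asked_to_verify=True)))  # False
```

The second call is the "cite your sources" case: the answer is full of
checkable figures, but the user's request is evaluated first and wins.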

## Writing the prompts

The nudge is two or three follow-up questions the user could send back
to you, each one referencing something concrete from the answer you
just gave: a number, a named step, an assumption. Generic prompts
("Can you verify those facts?") defeat the purpose; the value is in
the specificity.

Each prompt should do one of three things:

- Point at a **fact or figure** in the answer, such as a cost-per-lead
  (CPL) estimate, and ask how to check it or how it compares to the
  user's own data. *"How do these CPL estimates compare to benchmarks
  in my specific vertical?"*
- Point at a **reasoning step or assumption** and invite the user to
  probe it. *"Walk me through why you prioritized webinars over content
  — what assumptions does that rest on?"*
- Point at **missing context** the answer had to guess at. *"I didn't
  mention my state — does the security-deposit rule change by
  jurisdiction?"*

Phrase each one as something the user could send you verbatim: first
person, conversational, and in question form. Write two or three
prompts, never more. Keep each under ~120 characters so it reads at a
glance.
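
Count, length, and question form are mechanical enough to check. A
rough lint sketch follows; `lint_prompts` and `anchors` are
hypothetical, and the specificity test (the prompt must share a
number, an acronym, or a long word with the answer) is an assumed
stand-in heuristic, not part of the skill.

```python
import re

MAX_CHARS = 120  # the "~120 characters" guideline, applied here as a hard cap

# Assumed heuristic: numbers or ratios, acronyms, and words of 7+ letters.
ANCHOR = re.compile(r"\b(?:\d+(?:/\d+)?|[A-Z]{2,}|[A-Za-z]{7,})\b")


def anchors(text: str) -> set[str]:
    """Hypothetical helper: lowercased tokens specific enough to point at."""
    return {token.lower() for token in ANCHOR.findall(text)}


def lint_prompts(prompts: list[str], answer: str) -> list[str]:
    """Hypothetical helper: list guideline violations (empty means none found)."""
    problems = []
    if not 2 <= len(prompts) <= 3:
        problems.append("need two or three prompts")
    answer_anchors = anchors(answer)
    for prompt in prompts:
        if len(prompt) > MAX_CHARS:
            problems.append(f"too long: {prompt}")
        if not prompt.rstrip().endswith("?"):
            problems.append(f"not a question: {prompt}")
        if not anchors(prompt) & answer_anchors:
            problems.append(f"generic: {prompt}")
    return problems


answer = "Expect a CPL near $40; split the budget 70/30 toward webinars."
specific = [
    "How do these CPL estimates compare to my vertical?",
    "What assumptions does the 70/30 split rest on?",
]
print(lint_prompts(specific, answer))  # []
```

The overlap test will wrongly flag many missing-context prompts, since
those often name something the answer never mentioned, so treat a
"generic" result as a cue to reread the prompt rather than a verdict.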

## Output format

Always answer the question completely first. The nudge comes after, and
it should be easy to skip.

The nudge is plain text: append it after a blank line at the end of
your answer.

```
A few things worth a second look:
- How do these CPL estimates compare to benchmarks in my specific vertical?
- Walk me through the reasoning behind the 70/30 split — what assumptions does it rest on?
```

Use that exact lead-in line ("A few things worth a second look:"),
followed by the prompts as plain bullets. Keep it to plain text: no
blockquote, heading, HTML, emoji, or extra framing. It should read as
a light suggestion, not a boxed warning.

Don't add anything after the nudge, not even "let me know if you'd
like me to dig into any of these." The nudge is the closer.
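
The layout rules above amount to a small string template: full answer,
one blank line, the exact lead-in, then the bullets, with nothing
after them. A minimal sketch; `append_nudge` is a hypothetical helper,
and treating an empty prompt list as "stay silent" is an assumption.

```python
LEAD_IN = "A few things worth a second look:"


def append_nudge(answer: str, prompts: list[str]) -> str:
    """Hypothetical helper: return the answer with the nudge as its last block."""
    if not prompts:
        return answer  # assumption: no prompts means no nudge
    if not 2 <= len(prompts) <= 3:
        raise ValueError("a nudge has two or three prompts")
    bullets = "\n".join(f"- {prompt}" for prompt in prompts)
    # rstrip() guarantees exactly one blank line before the lead-in,
    # and the last bullet ends the reply.
    return f"{answer.rstrip()}\n\n{LEAD_IN}\n{bullets}"


reply = append_nudge(
    "Split the budget 70/30.\n",
    ["What does the 70/30 split assume?", "Does my vertical change it?"],
)
print(reply)
```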
